# Anthropic API fundamentals
A series of notebook tutorials covering the essentials of working with Claude models and the Anthropic SDK, including:

* [Getting an API key and making simple requests](./01_getting_started.ipynb)
* [Working with the messages format](./02_messages_format.ipynb)
* [Comparing capabilities and performance of the Claude model family](./03_models.ipynb)
* [Understanding model parameters](./04_parameters.ipynb)
* [Working with streaming responses](./05_Streaming.ipynb)
* [Vision prompting](./06_vision.ipynb)
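
As a preview of how the topics above fit together, here is a minimal sketch of a single request that combines an API key, the messages format, a model choice, and a model parameter. It assumes the `anthropic` Python package is installed and your key is in the `ANTHROPIC_API_KEY` environment variable. The helpers `build_request` and `ask`, the `CLAUDE_MODEL` variable, and the default parameter value are hypothetical and are not taken from the notebooks.

```python
import os


def build_request(prompt, model, max_tokens=256):
    """Hypothetical helper: collect the arguments for a single-turn request."""
    return {
        "model": model,
        "max_tokens": max_tokens,  # upper limit on generated tokens
        # Each message pairs a role with its content.
        "messages": [{"role": "user", "content": prompt}],
    }


def ask(client, request):
    """Hypothetical helper: send the request and return the reply text."""
    response = client.messages.create(**request)
    # Read the reply by block type, because the first block isn't always the answer.
    return "".join(block.text for block in response.content if block.type == "text")


if __name__ == "__main__":
    # CLAUDE_MODEL is a hypothetical variable holding the model name to use.
    model_name = os.environ.get("CLAUDE_MODEL")
    if model_name and os.environ.get("ANTHROPIC_API_KEY"):
        # Imported here so the helpers can be used without the SDK installed.
        from anthropic import Anthropic

        client = Anthropic()  # reads ANTHROPIC_API_KEY from the environment
        print(ask(client, build_request("Hello, Claude!", model_name)))
```

Reading the key and model name from the environment keeps credentials out of source files and lets you switch models without editing the code.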
